# Contributing

The best contribution is a fork.

This repo is a reference implementation: a worked example of one device
that speaks the BLE protocol described in [REFERENCE.md](REFERENCE.md).
It's not an actively maintained project, and we'd rather you build the
thing _you_ want than bend this one into it.

## So what should I do instead?

**Fork it and make it yours.** Swap the M5Stick for a Pi Pico W. Replace
the ASCII pets with an e-ink panel. Put it in a 3D-printed shell. Rip
out everything but `ble_bridge.cpp` and the JSON parser. The protocol is
the stable surface: `REFERENCE.md` is the contract, and this firmware is
just one way to honor it.

## What we will take

- Corrections to `REFERENCE.md` if the protocol docs are wrong or
  unclear
- Fixes for bugs that make the reference _not work as a reference_ —
  i.e., it doesn't pair, doesn't render, crashes on boot

## What we won't take

- New features, new pets, new screens
- Ports to other boards (fork!)
- Refactors, style changes, dependency bumps

If you're unsure which bucket your change falls in, it's likely the second one.
