# claude-desktop-buddy

Claude for macOS and Windows can connect Claude Cowork and Claude Code to
maker devices over Bluetooth Low Energy (BLE), so developers and makers can
build hardware that displays permission prompts, recent messages, and other
interactions. We've been impressed by the creativity of the maker community
around Claude, and this lightweight, opt-in API is our way of making it
easier to build fun little hardware devices that integrate with it.

> **Building your own device?** You don't need any of the code here. See
> **[REFERENCE.md](REFERENCE.md)** for the wire protocol: Nordic UART
> Service UUIDs, JSON schemas, and the folder push transport.

As an example, we built a desk pet on ESP32 that lives off permission
approvals and interaction with Claude. It sleeps when nothing's happening,
wakes when sessions start, gets visibly impatient when an approval prompt is
waiting, and lets you approve or deny right from the device.

<p align="center">
  <img src="docs/device.jpg" alt="M5StickC Plus running the buddy firmware" width="500">
</p>

## Hardware

The firmware targets ESP32 with the Arduino framework. As written, it
depends on the M5StickCPlus library for its display, IMU, and button
drivers, so you'll need either an M5StickC Plus or a fork that swaps in
drivers for your own board and pin layout.

## Flashing

Install
[PlatformIO Core](https://docs.platformio.org/en/latest/core/installation/),
then:

```bash
pio run -t upload
```

If you're starting from a previously flashed device, wipe it first:

```bash
pio run -t erase && pio run -t upload
```

Once the firmware is running, you can also wipe everything from the device
itself: **hold A → settings → reset → factory reset → tap twice**.

## Pairing

To pair your device with Claude, first enable developer mode (**Help →
Troubleshooting → Enable Developer Mode**). Then open the Hardware Buddy
window via **Developer → Open Hardware Buddy…**, click **Connect**, and pick
your device from the list. macOS will prompt for Bluetooth permission the
first time you connect; grant it.

<p align="center">
  <img src="docs/menu.png" alt="Developer → Open Hardware Buddy… menu item" width="420">
  <img src="docs/hardware-buddy-window.png" alt="Hardware Buddy window with Connect button and folder drop target" width="420">
</p>

Once paired, the bridge auto-reconnects whenever both sides are awake.

If the stick doesn't show up in the device list:

- Make sure it's awake (press any button)
- Check that bluetooth is on in the stick's settings menu

## Controls

|                         | Normal               | Pet         | Info        | Approval    |
| ----------------------- | -------------------- | ----------- | ----------- | ----------- |
| **A** (front)           | next screen          | next screen | next screen | **approve** |
| **B** (right)           | scroll transcript    | next page   | next page   | **deny**    |
| **Hold A**              | menu                 | menu        | menu        | menu        |
| **Power** (left, short) | toggle screen off    |             |             |             |
| **Power** (left, ~6s)   | hard power off       |             |             |             |
| **Shake**               | dizzy                |             |             | —           |
| **Face-down**           | nap (energy refills) |             |             |             |
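
If you're porting to another board, the A and B rows boil down to a small
lookup. This is a rough Python sketch of that mapping, not the firmware's
code; the names `SHORT_PRESS` and `button_action` are made up, and the
helper returns `None` for a held B, since the table doesn't list it.

```python
from typing import Optional

# Short-press actions per screen, copied from the controls table.
SHORT_PRESS = {
    "normal": {"A": "next screen", "B": "scroll transcript"},
    "pet": {"A": "next screen", "B": "next page"},
    "info": {"A": "next screen", "B": "next page"},
    "approval": {"A": "approve", "B": "deny"},
}


def button_action(screen: str, button: str, held: bool = False) -> Optional[str]:
    """Hypothetical helper: map a button event to its action."""
    if held:
        # Hold A opens the menu everywhere. The table doesn't list hold B.
        return "menu" if button == "A" else None
    return SHORT_PRESS[screen][button]
```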

The screen turns off automatically after 30s without interaction, but stays
on while an approval prompt is up. Any button press wakes it.
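
A minimal sketch of that timeout rule, assuming time is passed in as seconds
from a monotonic clock. `ScreenTimer` is a hypothetical name, and the manual
power-button toggle is left out.

```python
IDLE_TIMEOUT_S = 30.0  # from the README


class ScreenTimer:
    """Hypothetical model of the auto-off rule (no manual toggle)."""

    def __init__(self, now: float) -> None:
        self.last_input = now

    def press(self, now: float) -> None:
        # Any button press restarts the idle countdown.
        self.last_input = now

    def should_auto_off(self, now: float, approval_pending: bool) -> bool:
        # The screen is kept on while an approval prompt is up.
        return not approval_pending and now - self.last_input >= IDLE_TIMEOUT_S
```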

## ASCII pets

There are eighteen pets, each with seven animations (sleep, idle, busy,
attention, celebrate, dizzy, heart). Menu → "next pet" cycles through them
and shows a counter. Your choice is saved to NVS (the ESP32's non-volatile
storage), so it survives a reboot.

## GIF pets

If you want a custom GIF character instead of an ASCII buddy, drag a
character pack folder onto the drop target in the Hardware Buddy window. The
app streams it over BLE and the stick switches to GIF mode live. **Settings
→ delete char** reverts to ASCII mode.

A character pack is a folder with `manifest.json` and 96px-wide GIFs:

```json
{
  "name": "bufo",
  "colors": {
    "body": "#6B8E23",
    "bg": "#000000",
    "text": "#FFFFFF",
    "textDim": "#808080",
    "ink": "#000000"
  },
  "states": {
    "sleep": "sleep.gif",
    "idle": ["idle_0.gif", "idle_1.gif", "idle_2.gif"],
    "busy": "busy.gif",
    "attention": "attention.gif",
    "celebrate": "celebrate.gif",
    "dizzy": "dizzy.gif",
    "heart": "heart.gif"
  }
}
```
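
Before pushing a pack, you may want to check it against this format. The
sketch below is not one of the repo's tools: `check_pack` and `gif_width`
are hypothetical names.

```python
import json
import struct
from pathlib import Path


def gif_width(path: Path) -> int:
    # Bytes 6-7 of a GIF hold the logical screen width (little-endian uint16).
    with path.open("rb") as f:
        header = f.read(8)
    return struct.unpack("<H", header[6:8])[0]


def check_pack(folder) -> list:
    """Hypothetical check: return a list of problems (empty if none found)."""
    folder = Path(folder)
    manifest = json.loads((folder / "manifest.json").read_text(encoding="utf-8"))
    states = manifest.get("states", {})
    problems = []
    for entry in states.values():
        # A state maps to one filename or a list of filenames.
        for name in [entry] if isinstance(entry, str) else entry:
            path = folder / name
            if not path.is_file():
                problems.append(f"missing file: {name}")
            elif gif_width(path) != 96:
                problems.append(f"not 96px wide: {name}")
    return problems
```

For example, `check_pack("characters/bufo")` checks the bundled pack.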

Each state value can be a single filename or an array. Arrays rotate: each
time a GIF finishes its loop, the next one plays. This is handy for an idle
activity carousel, so the home screen doesn't loop one clip forever.
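
A small sketch of that rotation, assuming clips play in manifest order and
wrap back to the first; `clip_rotation` is a hypothetical name, not the
firmware's.

```python
from itertools import cycle


def clip_rotation(entry):
    """Hypothetical helper: yield the GIF to play on each successive loop."""
    # A single filename behaves like a one-element array.
    files = [entry] if isinstance(entry, str) else list(entry)
    return cycle(files)  # assumption: manifest order, wrapping at the end


idle = clip_rotation(["idle_0.gif", "idle_1.gif", "idle_2.gif"])
played = [next(idle) for _ in range(4)]  # one next() per finished loop
print(played)  # ['idle_0.gif', 'idle_1.gif', 'idle_2.gif', 'idle_0.gif']
```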

GIFs are 96px wide; heights up to ~140px fit on the 135×240 portrait screen.
Crop tight to the character, since transparent margins waste screen space
and shrink the sprite. `tools/prep_character.py` handles the resize: feed it
source GIFs of any size and it produces a 96px-wide set where the character
is at the same scale in every state.
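
Stretching each GIF to 96px on its own would make the character grow and
shrink between states. One way around that is a single shared scale factor,
sketched below. This is not necessarily how `prep_character.py` does it: it
assumes the sources are tightly cropped and drawn at the same scale, and the
function names and sample sizes are made up.

```python
TARGET_W = 96  # required GIF width
MAX_H = 140    # approximate height limit


def shared_scale(sizes: dict) -> float:
    """Hypothetical: largest factor at which every state still fits."""
    widest = max(w for w, _ in sizes.values())
    tallest = max(h for _, h in sizes.values())
    return min(TARGET_W / widest, MAX_H / tallest)


def scaled_sizes(sizes: dict) -> dict:
    # Assumption: all sources already draw the character at the same scale.
    k = shared_scale(sizes)
    return {s: (round(w * k), round(h * k)) for s, (w, h) in sizes.items()}


# Illustrative (width, height) values, not real assets.
sources = {"sleep": (384, 200), "idle": (192, 240), "celebrate": (320, 400)}
print(scaled_sizes(sources))
# {'sleep': (96, 50), 'idle': (48, 60), 'celebrate': (80, 100)}
```

Results narrower than 96px would then be padded out to a 96px-wide canvas.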

The whole folder must be under 1.8MB. If it's too big,
`gifsicle --lossy=80 -O3 --colors 64` typically cuts GIF size by 40–60%.
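
A quick way to check the budget before dragging the folder over. This sketch
checks against 1,800,000 bytes (the stricter reading of 1.8MB) and counts the
files the desktop sends: regular files in the folder, with no recursion and
dotfiles skipped; the helper names are hypothetical.

```python
from pathlib import Path

LIMIT_BYTES = 1_800_000  # 1.8MB in decimal megabytes


def pack_size(folder) -> int:
    # The desktop sends regular files only (no recursion, dotfiles skipped).
    return sum(
        p.stat().st_size
        for p in Path(folder).iterdir()
        if p.is_file() and not p.name.startswith(".")
    )


def fits(folder) -> bool:
    """Hypothetical helper: True if the pack is under the size limit."""
    return pack_size(folder) < LIMIT_BYTES
```

At those typical savings, a pack of roughly 3.0MB (40% cut) to 4.5MB (60%
cut) before compression lands right around the limit.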

See `characters/bufo/` for a working example.

If you're iterating on a character and would rather skip the BLE round-trip,
`tools/flash_character.py characters/bufo` stages it into `data/` and runs
`pio run -t uploadfs` directly over USB.

## The seven states

| State       | Trigger                     | Feel                        |
| ----------- | --------------------------- | --------------------------- |
| `sleep`     | bridge not connected        | eyes closed, slow breathing |
| `idle`      | connected, nothing urgent   | blinking, looking around    |
| `busy`      | sessions actively running   | sweating, working           |
| `attention` | approval pending            | alert, **LED blinks**       |
| `celebrate` | level up (every 50K tokens) | confetti, bouncing          |
| `dizzy`     | you shook the stick         | spiral eyes, wobbling       |
| `heart`     | approved in under 5s        | floating hearts             |

## Project layout

```
src/
  main.cpp       — loop, state machine, UI screens
  buddy.cpp      — ASCII species dispatch + render helpers
  buddies/       — one file per species, seven anim functions each
  ble_bridge.cpp — Nordic UART service, line-buffered TX/RX
  character.cpp  — GIF decode + render
  data.h         — wire protocol, JSON parse
  xfer.h         — folder push receiver
  stats.h        — NVS-backed stats, settings, owner, species choice
characters/      — example GIF character packs
tools/           — generators and converters
```

## Availability

The BLE API is only available when the desktop apps are in developer mode
(**Help → Troubleshooting → Enable Developer Mode**). It's intended for
makers and developers and isn't an officially supported product feature.
