# Hardware Buddy BLE Protocol

This is the wire protocol the Claude desktop apps speak over Bluetooth LE.
You don't need anything from this repository to implement it. Any device
that can advertise the Nordic UART Service and parse newline-delimited JSON
will work: Arduino, ESP32, nRF52, a Raspberry Pi with a BLE dongle.

## Enabling the bridge

The BLE bridge is off by default. In Claude for macOS or Windows:

1. **Help → Troubleshooting → Enable Developer Mode** — adds a **Developer**
   menu to the menu bar.
2. **Developer → Open Hardware Buddy…** — opens the pairing window.
3. Click **Connect** and pick your device from the scan list. The OS will
   prompt for Bluetooth permission on first use.

Once paired, the bridge reconnects automatically in the background; you only
need the window open for initial pairing, the stats panel, or the folder drop
target.

## Transport

**BLE Nordic UART Service** (the de-facto serial-over-BLE standard):

|                               | UUID                                   |
| ----------------------------- | -------------------------------------- |
| Service                       | `6e400001-b5a3-f393-e0a9-e50e24dcca9e` |
| RX (desktop → device, write)  | `6e400002-b5a3-f393-e0a9-e50e24dcca9e` |
| TX (device → desktop, notify) | `6e400003-b5a3-f393-e0a9-e50e24dcca9e` |

Advertise the Nordic UART Service with a device name starting with `Claude`
so the device picker's filter includes you. Appending a few bytes of your BT
MAC keeps multiple devices distinguishable in the picker.
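
A minimal sketch of building such a name. Only the `Claude` prefix comes from
the protocol; the `advertised_name` helper, the `-` separator, the two-byte
suffix, and the sample MAC are illustrative assumptions.

```python
def advertised_name(mac: str) -> str:
    """Hypothetical helper: derive a picker-friendly name from a BT MAC."""
    # Assumption: the MAC is given as six colon-separated hex octets.
    octets = mac.split(":")
    if len(octets) != 6:
        raise ValueError(f"expected 6 octets, got {len(octets)}")
    # Assumption: "-" plus the last two octets; only the prefix is required.
    return "Claude-" + "".join(octets[-2:]).upper()


print(advertised_name("a4:cf:12:9b:3e:7d"))  # Claude-3E7D
```

A legacy advertising payload holds 31 bytes. Flags (3 bytes) and the 128-bit
service UUID (18 bytes) leave room for only 8 bytes of name, so a longer name
like this one usually goes in the scan response.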

Everything on the wire is UTF-8 JSON: one object per line, terminated with
`\n`. Notifications fragment at the MTU boundary, and the desktop reassembles
multi-packet lines on its end, so just send the bytes. Your device needs to
do the same reassembly: accumulate bytes until you see `\n`, then parse.
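
A minimal sketch of the framing in both directions, independent of any BLE
stack. `LineReader`, `packets`, the 8192-byte cap, and the choice to skip
malformed lines are assumptions; 23 is the BLE default ATT MTU, so pass your
negotiated value if it is larger.

```python
import json


class LineReader:
    """Hypothetical helper: reassembles RX writes into parsed JSON messages."""

    def __init__(self, max_line: int = 8192):
        self._buf = bytearray()
        self._max_line = max_line  # assumption: cap on an unterminated line

    def feed(self, data: bytes) -> list:
        """Append one write and return every message it completed."""
        self._buf.extend(data)
        messages = []
        while (end := self._buf.find(b"\n")) != -1:
            line = bytes(self._buf[:end])
            del self._buf[:end + 1]
            try:
                # Decode only whole lines: a packet can split a UTF-8 character.
                messages.append(json.loads(line.decode("utf-8")))
            except ValueError:
                continue  # assumption: skip malformed or empty lines
        if len(self._buf) > self._max_line:
            self._buf.clear()  # drop a runaway line instead of growing forever
        return messages


def packets(message: dict, att_mtu: int = 23) -> list:
    """Hypothetical helper: split one message into notification payloads."""
    line = json.dumps(message, separators=(",", ":")).encode("utf-8") + b"\n"
    size = att_mtu - 3  # a notification spends 3 bytes on opcode and handle
    return [line[i:i + size] for i in range(0, len(line), size)]


reader = LineReader()
received = []
for packet in packets({"ack": "status", "ok": True}):
    received += reader.feed(packet)
print(received)  # [{'ack': 'status', 'ok': True}]
```

`feed` returns a list because a single write may complete zero, one, or
several lines.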

## Heartbeat snapshot

The desktop apps send a heartbeat snapshot whenever something changes, plus
a keepalive every 10 seconds. It is pretty-printed here; on the wire it is a
single line:

```json
{
  "total": 3,
  "running": 1,
  "waiting": 1,
  "msg": "approve: Bash",
  "entries": ["10:42 git push", "10:41 yarn test", "10:39 reading file..."],
  "tokens": 184502,
  "tokens_today": 31200,
  "prompt": {
    "id": "req_abc123",
    "tool": "Bash",
    "hint": "rm -rf /tmp/foo"
  }
}
```

| Field          | Meaning                                                                           |
| -------------- | --------------------------------------------------------------------------------- |
| `total`        | Count of all sessions                                                             |
| `running`      | Sessions actively generating                                                      |
| `waiting`      | Sessions blocked on a permission prompt                                           |
| `msg`          | One-line summary suitable for a small display                                     |
| `entries`      | Recent transcript lines, newest first (capped to a few)                           |
| `tokens`       | Cumulative output tokens since the desktop app started                            |
| `tokens_today` | Output tokens since local midnight (persisted, survives restart)                  |
| `prompt`       | Only present when a permission decision is needed. The `id` is what you echo back |

A few useful derived signals: `running > 0` means at least one session is
actively generating, `waiting > 0` means a permission prompt is blocking a
session, and `total == 0` means nothing is open. For a daily counter, use
`tokens_today`, which resets at local midnight.
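
One way to collapse those signals into a single display state is sketched
here. The state names are the ones the repository's README uses; spotting a
snapshot by its `total` key is an assumption, not part of the protocol.

```python
def is_snapshot(msg: dict) -> bool:
    # Assumption: only heartbeat snapshots have "total" without a "cmd" field
    # (char_begin also carries "total", but it has "cmd").
    return "total" in msg and "cmd" not in msg


def display_state(snapshot: dict) -> str:
    """Hypothetical mapping from a snapshot to a state name."""
    if snapshot.get("waiting", 0) > 0:
        return "attention"  # checked first: the user has to act
    if snapshot.get("running", 0) > 0:
        return "busy"
    return "idle"  # connected, nothing urgent


print(display_state({"total": 3, "running": 1, "waiting": 1}))  # attention
```

`waiting` outranks `running` here because both can be nonzero at once, as in
the sample snapshot, and only the blocked session needs the user.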

If you don't receive a snapshot for ~30 seconds, treat the connection as
dead.
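
A minimal watchdog sketch for that rule. The `Watchdog` class and its
injectable `clock` parameter are hypothetical; the 30-second default comes
from the text.

```python
import time


class Watchdog:
    """Hypothetical helper: tracks whether snapshots are still arriving."""

    def __init__(self, timeout_s: float = 30.0, clock=time.monotonic):
        self._timeout_s = timeout_s
        self._clock = clock
        self._last = None  # no snapshot seen yet

    def feed(self) -> None:
        """Call on every snapshot, keepalives included."""
        self._last = self._clock()

    def alive(self) -> bool:
        if self._last is None:
            return False
        return self._clock() - self._last < self._timeout_s


dog = Watchdog()
print(dog.alive())  # False
dog.feed()
print(dog.alive())  # True
```

Thirty seconds spans three keepalive intervals, so one late snapshot doesn't
trip it. A monotonic clock keeps a wall-clock change (such as applying the
time sync) from skewing the timeout.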

## Turn events

Each completed turn also fires a one-shot event containing the raw SDK
content array: text blocks, tool calls, and any other content from the
message. Events that serialize to more than 4KB (measured in UTF-8 bytes,
not characters) are dropped.

```json
{
  "evt": "turn",
  "role": "assistant",
  "content": [{ "type": "text", "text": "..." }]
}
```
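
A small display often needs only the text. This sketch pulls it out and
ignores every other block type; the `turn_text` helper is hypothetical.

```python
def turn_text(event: dict) -> str:
    """Hypothetical helper: join the text blocks of a turn event."""
    if event.get("evt") != "turn":
        return ""
    # Filter by type so unfamiliar block types are skipped rather than fatal.
    return "\n".join(
        block.get("text", "")
        for block in event.get("content", [])
        if block.get("type") == "text"
    )


event = {
    "evt": "turn",
    "role": "assistant",
    "content": [
        {"type": "text", "text": "Running tests."},
        {"type": "tool_use", "id": "toolu_abc123", "name": "Bash", "input": {"command": "yarn test"}},
    ],
}
print(turn_text(event))  # Running tests.
```

Because oversized events are dropped, treat turn events as best-effort and
don't rely on them to count turns.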

## Permission decisions

When a snapshot includes `prompt`, your device can answer it. Send one of:

```json
{"cmd":"permission","id":"req_abc123","decision":"once"}
{"cmd":"permission","id":"req_abc123","decision":"deny"}
```

The `id` must match `prompt.id` exactly. The desktop forwards the decision to
the session manager: `"once"` approves the tool call, `"deny"` rejects it.
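
A minimal sketch that turns a button press into the line to send on TX. The
`permission_reply` helper and its `approved` flag are hypothetical; the
message fields are the ones shown above.

```python
import json
from typing import Optional


def permission_reply(snapshot: dict, approved: bool) -> Optional[bytes]:
    """Hypothetical helper: build the reply line, or None if nothing is pending."""
    prompt = snapshot.get("prompt")
    if prompt is None:
        return None  # no decision requested, so send nothing
    msg = {
        "cmd": "permission",
        "id": prompt["id"],  # echoed back verbatim
        "decision": "once" if approved else "deny",
    }
    return (json.dumps(msg, separators=(",", ":")) + "\n").encode("utf-8")


shown = {"prompt": {"id": "req_abc123", "tool": "Bash", "hint": "rm -rf /tmp/foo"}}
print(permission_reply(shown, approved=False))
# b'{"cmd":"permission","id":"req_abc123","decision":"deny"}\n'
```

Pass the snapshot that was on screen when the button was pressed, so the user
never approves a newer prompt they haven't seen.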

## One-shot on connect

The desktop sends two messages once per connection, right after connecting.

Time sync (epoch seconds, then the timezone offset in seconds):

```json
{ "time": [1775731234, -25200] }
```
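
A sketch of converting that pair to local time, assuming the offset is
seconds east of UTC (so `-25200` is UTC-7 and local time is epoch plus
offset). `local_time` is a hypothetical helper.

```python
from datetime import datetime, timedelta, timezone


def local_time(msg: dict) -> datetime:
    """Hypothetical helper: convert a time-sync message to local time."""
    epoch_s, offset_s = msg["time"]
    # Assumption: offset_s is seconds east of UTC (negative means west).
    return datetime.fromtimestamp(epoch_s, timezone(timedelta(seconds=offset_s)))


print(local_time({"time": [1775731234, -25200]}).isoformat())
# 2026-04-09T03:40:34-07:00
```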

Owner name (the user's first name from their account). This one has a `cmd`
field, so ack it like any other command:

```json
{ "cmd": "owner", "name": "Felix" }
```

## Commands and acks

Any command the desktop sends with a `cmd` field expects a matching ack:

```json
{ "ack": "<same as cmd>", "ok": true, "n": 0 }
```

If you couldn't carry out the command, set `"ok": false` and optionally add
`"error": "..."`. `n` is a generic counter (e.g. bytes written for chunk
acks, otherwise 0).

| Command                          | Effect                   | Ack you send back            |
| -------------------------------- | ------------------------ | ---------------------------- |
| `{"cmd":"status"}`               | requests device status   | see Status response below    |
| `{"cmd":"name","name":"Clawd"}`  | sets device display name | `{"ack":"name","ok":true}`   |
| `{"cmd":"owner","name":"Felix"}` | sets owner name          | `{"ack":"owner","ok":true}`  |
| `{"cmd":"unpair"}`               | erases stored BLE bonds  | `{"ack":"unpair","ok":true}` |
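
A minimal dispatcher for these commands, for a device that doesn't accept
folder pushes. `handle_command`, the `state` dict, the `erase_bonds` callback
(standing in for your BLE stack's bond removal), and the error strings are
assumptions.

```python
from typing import Callable, Optional


def handle_command(
    msg: dict, state: dict, erase_bonds: Callable[[], None]
) -> Optional[dict]:
    """Hypothetical dispatcher: return the ack to send, or None to stay silent."""
    cmd = msg.get("cmd")
    if cmd is None:
        return None  # snapshots, turn events, and time sync need no ack
    if cmd == "char_begin":
        return None  # withholding this ack declines the folder push
    if cmd == "status":
        # Status fields are optional, so report only what is known.
        data = {"name": state["name"]} if "name" in state else {}
        return {"ack": "status", "ok": True, "data": data}
    if cmd in ("name", "owner"):
        if not isinstance(msg.get("name"), str):
            return {"ack": cmd, "ok": False, "error": "missing name"}
        state[cmd] = msg["name"]
    elif cmd == "unpair":
        erase_bonds()  # assumption: supplied by your BLE stack glue
    else:
        # Assumption: unknown commands get an explicit failure ack.
        return {"ack": cmd, "ok": False, "error": "unsupported"}
    return {"ack": cmd, "ok": True, "n": 0}


state = {}
print(handle_command({"cmd": "owner", "name": "Felix"}, state, lambda: None))
# {'ack': 'owner', 'ok': True, 'n': 0}
```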

**Status response.** The desktop polls this every couple of seconds to
populate the Hardware Buddy window's stats panel:

```json
{
  "ack": "status",
  "ok": true,
  "data": {
    "name": "Clawd",
    "sec": true,
    "bat": { "pct": 87, "mV": 4012, "mA": -120, "usb": true },
    "sys": { "up": 8412, "heap": 84200 },
    "stats": { "appr": 42, "deny": 3, "vel": 8, "nap": 12, "lvl": 5 }
  }
}
```

You can omit fields you don't have. A negative `bat.mA` means the battery is
charging.
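
A sketch of building the ack while leaving out unknown readings. The
`status_ack` helper is hypothetical, and the example assumes a fuel gauge
that reports charging current as positive, so its sign is flipped.

```python
def status_ack(name: str, encrypted: bool, **groups: dict) -> dict:
    """Hypothetical helper: build a status ack, omitting unknown values."""
    data = {"name": name, "sec": encrypted}
    for key, fields in groups.items():
        known = {k: v for k, v in fields.items() if v is not None}
        if known:  # drop a group entirely when nothing in it is known
            data[key] = known
    return {"ack": "status", "ok": True, "data": data}


gauge_ma = 120  # assumption: this gauge reports charging as positive
ack = status_ack(
    "Clawd",
    True,
    bat={"pct": 87, "mV": 4012, "mA": -gauge_ma, "usb": True},
    sys={"up": 8412, "heap": None},
    stats={},
)
print(ack["data"]["sys"])  # {'up': 8412}
```

Filtering on `is not None` rather than truthiness keeps real zero and `false`
readings such as `"usb": false`.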

## Folder push

The Hardware Buddy window has a drop target. Dropping a folder there streams
its top-level files to your device. The transport is content-agnostic: GIFs,
config blobs, firmware images, or anything else, as long as the total is
under 1.8MB.

```
desktop:  {"cmd":"char_begin","name":"bufo","total":184320}
device:   {"ack":"char_begin","ok":true}

desktop:  {"cmd":"file","path":"manifest.json","size":412}
device:   {"ack":"file","ok":true}
desktop:  {"cmd":"chunk","d":"<base64>"}
device:   {"ack":"chunk","ok":true,"n":<bytes_written_so_far>}
          ...repeat chunk until file is done...
desktop:  {"cmd":"file_end"}
device:   {"ack":"file_end","ok":true,"n":<final_size>}

          ...repeat file/chunk/file_end for each file...

desktop:  {"cmd":"char_end"}
device:   {"ack":"char_end","ok":true}
```

The desktop sends every regular file in the folder (no recursion, dotfiles
skipped), base64-encodes each chunk, and waits for each ack before sending
the next message. You decode and append; the protocol is sequential, so you
don't need to buffer whole files.
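
A minimal sketch of the device side of that exchange. `FolderReceiver` and
the `open_file` callback are hypothetical, and it assumes `n` counts bytes in
the current file and that a size mismatch should fail `file_end`.

```python
import base64
import os
import tempfile


class FolderReceiver:
    """Hypothetical helper: streams pushed files out chunk by chunk."""

    def __init__(self, open_file):
        # open_file(path) returns a writable binary file; validate path there.
        self._open_file = open_file
        self._file = None
        self._expected = 0
        self._written = 0

    def handle(self, msg: dict) -> dict:
        cmd = msg["cmd"]
        try:
            n = self._step(cmd, msg)
        except (KeyError, ValueError, OSError) as exc:
            return {"ack": cmd, "ok": False, "error": str(exc)}
        return {"ack": cmd, "ok": True, "n": n}

    def _close(self) -> None:
        if self._file is not None:
            self._file.close()
            self._file = None

    def _step(self, cmd: str, msg: dict) -> int:
        if cmd in ("char_begin", "char_end"):
            self._close()  # release any file left open by an aborted push
            return 0
        if cmd == "file":
            self._close()
            self._expected, self._written = msg["size"], 0
            self._file = self._open_file(msg["path"])
            return 0
        if cmd not in ("chunk", "file_end"):
            raise ValueError("unsupported")
        if self._file is None:
            raise ValueError("no open file")
        if cmd == "chunk":
            # Each chunk is encoded separately, so it decodes on its own.
            data = base64.b64decode(msg["d"], validate=True)
            self._file.write(data)
            self._written += len(data)  # assumption: n is per file
            return self._written
        self._close()  # file_end
        if self._written != self._expected:
            raise ValueError("size mismatch")  # assumption: report as failure
        return self._written


with tempfile.TemporaryDirectory() as root:
    # Demo only: basename() keeps writes inside the temporary directory.
    rx = FolderReceiver(
        lambda path: open(os.path.join(root, os.path.basename(path)), "wb")
    )
    acks = [rx.handle(m) for m in (
        {"cmd": "char_begin", "name": "demo", "total": 5},
        {"cmd": "file", "path": "a.txt", "size": 5},
        {"cmd": "chunk", "d": "aGVs"},  # "hel"
        {"cmd": "chunk", "d": "bG8="},  # "lo"
        {"cmd": "file_end"},
        {"cmd": "char_end"},
    )]
print([a["n"] for a in acks])  # [0, 0, 3, 5, 5, 0]
```

Only one decoded chunk is held in memory at a time. See Security and pairing
for what `open_file` should reject.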

`char_begin.name` is whatever the folder is called, unless the folder
contains a `manifest.json` with a `"name"` field, in which case that wins.
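
If you script a stand-in for the desktop to test your firmware, the rule can
be sketched like this. `push_name` is hypothetical.

```python
import json
import tempfile
from pathlib import Path


def push_name(folder: Path) -> str:
    """Hypothetical helper: the manifest's "name" wins over the folder name."""
    try:
        manifest = json.loads((folder / "manifest.json").read_text(encoding="utf-8"))
    except FileNotFoundError:
        return folder.name  # missing manifest
    return manifest.get("name", folder.name)


with tempfile.TemporaryDirectory() as tmp:
    folder = Path(tmp) / "frog"
    folder.mkdir()
    before = push_name(folder)
    (folder / "manifest.json").write_text('{"name": "bufo"}', encoding="utf-8")
    after = push_name(folder)
print(before, after)  # frog bufo
```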

If your device doesn't want pushed files, don't ack `char_begin`. The
desktop times out after a few seconds and tells the user it failed.

## Security and pairing

The desktop app connects whether or not your device requests link
encryption, but transcript snippets and tool-call hints flow over this
link, so an unencrypted device is sniffable by anyone in radio range
with a cheap nRF dongle. You should require **LE Secure Connections
bonding**: mark your NUS characteristics (and the TX CCCD) as
encrypted-only and advertise DisplayOnly IO capability. The first GATT
access then triggers OS pairing — the desktop prompts the user for the
6-digit passkey your device displays — and the link is AES-CCM-encrypted
from then on. Reconnects reuse the stored LTK without re-prompting.

Two protocol hooks tie into pairing:

- Include `"sec": true` in your status ack's `data` once the link is
  encrypted (or `false`/omit it if you don't bond).
- Handle `{"cmd":"unpair"}` by erasing your stored bonds. The desktop
  sends this when the user clicks **Forget**, so the next pairing shows
  a fresh passkey. Ack it like any other command.

If you accept the folder-push protocol, validate `file.path` before
writing. The desktop sends whatever filenames are in the dropped folder,
so reject `..` and absolute paths unless your filesystem holds nothing
you'd mind having overwritten.
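
A sketch of a stricter check than that minimum. Pushes are flat and skip
dotfiles, so a legitimate `path` should be a bare filename. `is_safe_name`
and the 64-byte limit are assumptions; adjust the limit to your filesystem.

```python
def is_safe_name(path: str, max_bytes: int = 64) -> bool:
    """Hypothetical check: accept only a bare, visible filename."""
    if not path or path.startswith("."):
        return False  # covers "", ".", "..", and dotfiles
    if any(ch in path for ch in "/\\:\0"):
        return False  # separators, drive letters, and embedded NULs
    # Assumption: 64 bytes stands in for your filesystem's name limit.
    return len(path.encode("utf-8")) <= max_bytes


print(is_safe_name("manifest.json"))  # True
print(is_safe_name("../config.bin"))  # False
```

Rejecting every separator is simpler to get right than normalizing a path
and checking where it lands. On rejection, ack `file` with `"ok": false`.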

## Availability

The BLE API is only available when the desktop apps are in developer mode
(**Help → Troubleshooting → Enable Developer Mode**). It's intended for
makers and developers and isn't an officially supported product feature.
